# run1-toml: preserved run artifacts

These are RUN ARTIFACTS, not runnable demos.
They were preserved from the kit's first dogfood run, which migrated toml 0.10.2 (PyPI, MIT, by uiri and contributors; analyzed, never vendored).
To point the parity harness (`py_side.py` / `node_side.mjs`) at a local clone, set `TOML_SRC` (Python source checkout) and `TOML_TS_DIST` (built TypeScript dist).
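
A minimal preflight sketch for checking those two variables before pointing the harness at a clone. It is not part of the harness: the helper `harness_env_problems` is hypothetical.

```python
import os
from pathlib import Path

# The two variables the parity harness is configured with.
REQUIRED_VARS = {
    "TOML_SRC": "Python source checkout",
    "TOML_TS_DIST": "built TypeScript dist",
}


def harness_env_problems(env):
    """Hypothetical helper: return one message per missing or unusable variable."""
    problems = []
    for name, meaning in REQUIRED_VARS.items():
        value = env.get(name)
        if not value:
            # Unset and empty values are reported the same way.
            problems.append(f"{name} is not set ({meaning})")
        elif not Path(value).exists():
            problems.append(f"{name} does not exist: {value}")
    return problems


if __name__ == "__main__":
    # Print any problems found in the current environment.
    for problem in harness_env_problems(os.environ):
        print(problem)
```

The check only confirms that the paths exist; it does not verify the toml version or that the dist has been built.
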
For the receipts behind these artifacts, see [../../RUN-NOTES.md](../../RUN-NOTES.md).
