# Translation Rulebook — Python (toml 0.10.2) → TypeScript

META-RULE: if two agents could answer a question differently, the answer goes
in this file. Read this whole document before writing any code. This file is
read-only inside loops: amendments are queued, never self-applied.

## 0. Scope and posture
- Structure-preserving. One .py file -> one .ts file, same function/class
  boundaries, same control flow. You are translating, not improving.
- CHEAP-REFEREE VARIANT: `tsc` runs INSIDE the loop (strict mode). A draft that
  does not typecheck is not done. (This replaces the "don't run the compiler"
  rule; it is the documented Step 4 dissolution for cheap typecheckers.)
- The first pass optimizes for behavioral fidelity, not performance. Mark
  known-slow translations with `PERF(port):` and move on.

## 1. Ecosystem
- ZERO runtime dependencies, matching the source. Node stdlib only.
- Target: ES2022 modules, strict tsconfig (committed at repo root).
- `any` is BANNED. Use `unknown` + narrowing. Each exception needs a
  `TODO(port):` justification on the same line.
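
A minimal sketch of the `any` rule, showing the default form and a marked
exception. `key_length`, `call_hook`, and their messages are hypothetical names
for illustration, not functions from the source.

```typescript
// Hypothetical helper: accept `unknown`, narrow, then use.
function key_length(key: unknown): number {
  if (typeof key !== 'string') {
    throw new TypeError('key must be a string');
  }
  return key.length; // `key` is narrowed to string here
}

// Hypothetical exception: the justification shares a line with `any`.
function call_hook(hook: any): unknown { // TODO(port): hook type not yet known
  return hook();
}
```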

## 2. Constructs with no equivalent — canonical mappings
| Python | TypeScript |
|---|---|
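| `dict` | `Record<string, TomlValue>` via plain object. JS preserves insertion order for string keys, except integer-like keys (e.g. `"1"`), which enumerate first in ascending order. This also makes ordered.py's `OrderedDict` variant a no-op shim; port it anyway, 1:1, with a comment |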
| `None` (data) | `null`; never `undefined` in data structures |
| optional parameter defaulting to `None` (`param=None`) | `param?: T` in signatures |
| `str` / `unicode` | `string` |
| `int` / `float` (both) | `number`. TOML ints beyond `Number.MAX_SAFE_INTEGER`: add a `TODO(port)` marker, translate as `number` |
| `datetime` / `date` / `time` + `TomlTz` | `TomlDateTime` / `TomlDate` / `TomlTime` classes in tz.ts storing components + raw offset string; `toISOString()` for output. Do NOT use JS `Date` as the data model (it is mutable, and its millisecond resolution loses Python's microseconds) |
| `TomlDecodeError(msg, doc, pos)` | `class TomlDecodeError extends Error {doc: string; pos: number; lineno: number; colno: number}`; same fields, same construction sites |
| `isinstance(x, T)` chains | `typeof` / `instanceof` narrowing in the same order |
| io file objects in `load()` | `load()` accepts only a string path or an array of paths; file-like objects: `TODO(port)` marker + throw `TypeError` (parity scenarios do not exercise them) |
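
A minimal sketch of the `TomlDecodeError` row. The four fields come from the
table; the 1-based line/column arithmetic and the message template are
assumptions to check against decoder.py before use.

```typescript
class TomlDecodeError extends Error {
  doc: string;
  pos: number;
  lineno: number;
  colno: number;

  constructor(msg: string, doc: string, pos: number) {
    const before = doc.slice(0, pos);
    // Assumption: 1-based line = newlines before pos, plus one.
    const lineno = before.split('\n').length;
    // Assumption: 1-based column. lastIndexOf returns -1 on the first line,
    // like Python's str.rfind, so the same subtraction covers both cases.
    const colno = pos - before.lastIndexOf('\n');
    // Assumption: message template; confirm against decoder.py.
    super(`${msg} (line ${lineno} column ${colno} char ${pos})`);
    this.doc = doc;
    this.pos = pos;
    this.lineno = lineno;
    this.colno = colno;
  }
}

const decode_err = new TomlDecodeError('bad value', 'a = 1\nb = ?\n', 10);
console.log(decode_err.message); // bad value (line 2 column 5 char 10)
```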
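
A minimal sketch of the datetime row: components are stored immutably, so
microseconds and the original offset survive to output. `DateTimeParts`, the
field names, and emitting the offset verbatim are assumptions, not the tz.ts
contract.

```typescript
// Hypothetical component record.
interface DateTimeParts {
  year: number;
  month: number;
  day: number;
  hour: number;
  minute: number;
  second: number;
  microsecond: number;
}

class TomlDateTime {
  readonly parts: Readonly<DateTimeParts>;
  readonly raw_offset: string | null; // null = no offset, per the None -> null row

  constructor(parts: DateTimeParts, raw_offset: string | null) {
    this.parts = Object.freeze({ ...parts }); // copy, then freeze
    this.raw_offset = raw_offset;
  }

  toISOString(): string {
    const pad = (n: number, width: number): string =>
      String(n).padStart(width, '0');
    const p = this.parts;
    const date = `${pad(p.year, 4)}-${pad(p.month, 2)}-${pad(p.day, 2)}`;
    const time = `${pad(p.hour, 2)}:${pad(p.minute, 2)}:${pad(p.second, 2)}`;
    // Like Python's isoformat(): six fraction digits, omitted when zero.
    const frac = p.microsecond === 0 ? '' : `.${pad(p.microsecond, 6)}`;
    // Assumption: the raw offset string is emitted unchanged.
    return `${date}T${time}${frac}${this.raw_offset ?? ''}`;
  }
}

const sample_dt = new TomlDateTime(
  { year: 1979, month: 5, day: 27, hour: 0, minute: 32, second: 0, microsecond: 999999 },
  '-07:00',
);
console.log(sample_dt.toISOString()); // 1979-05-27T00:32:00.999999-07:00
```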

## 3. Escape hatch
- Markers: `TODO(port):` deferred decision · `PERF(port):` known slow · both greppable, exact format.
- Every translated file ends with: `// PORT STATUS: confidence=<high|medium|low> todos=<N>`
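
Because the format is exact, the trailer can be checked mechanically. A minimal
sketch, assuming `todos` counts the `TODO(port):` markers in the same file;
`checkPortStatus` is a hypothetical name, not existing tooling.

```typescript
// The trailer must be the last non-whitespace text in the file.
const TRAILER = /\/\/ PORT STATUS: confidence=(high|medium|low) todos=(\d+)\s*$/;

// Hypothetical check: trailer present and its count matches the markers.
function checkPortStatus(source: string): boolean {
  const match = TRAILER.exec(source);
  if (match === null) return false;
  // Assumption: todos = number of TODO(port) markers in the file.
  const todos = source.split('TODO(port):').length - 1;
  return Number(match[2]) === todos;
}

const sample_file = [
  'const n = 1; // TODO(port): big ints',
  '// PORT STATUS: confidence=medium todos=1',
].join('\n');
console.log(checkPortStatus(sample_file)); // true
```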

## 4. Naming and output paths
- `toml/<name>.py` -> `src/<name>.ts`; `toml/__init__.py` -> `src/index.ts`
- ALL function, class, method, and parameter names are preserved EXACTLY from
  source (including snake_case). Parity debugging beats TS style. No renames.
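
A minimal sketch of the no-renames rule on a hypothetical function
(`join_keys` is not in the source). Names and control flow carry over
unchanged; only the `=None` default becomes an optional parameter.

```typescript
// Hypothetical Python original:
//   def join_keys(key_parts, key_sep=None):
//       if key_sep is None:
//           key_sep = "."
//       return key_sep.join(key_parts)
function join_keys(key_parts: string[], key_sep?: string): string {
  if (key_sep === undefined) {
    key_sep = '.';
  }
  return key_parts.join(key_sep);
}

console.log(join_keys(['a', 'b'])); // a.b
```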

## 5. Gap inventory
- Nullability and union-type contracts are looked up in
  `migration/inventory.tsv`, not decided. A missing site is an inventory bug:
  flag it, apply the most conservative type, add `TODO(port)`, keep moving.

## AMENDMENT LOG (applied at gates by the human/orchestrator, never in-loop)
- A1 (post-inventory): Section 2 (S2) gains a row. The `InlineTableDict` sentinel
  (decoder.py:631, dynamic multiple inheritance at :644, inexpressible in TS)
  maps to a Symbol brand:
  `const INLINE_TABLE = Symbol('toml.inline_table')` set on the plain object;
  `isInlineTable()` checks the brand. Chosen over a class because the value
  must satisfy both `isTable()` and the dict -> plain-object mapping. Source:
  inventory UNKNOWN row encoder.py:227, confirmed by skeptic review.

- A2 (post-stress-test, 10 amendments from diff-report.md):
  1. S0: source defects are reproduced bug-for-bug, marked `BUG(port): <repro>` (3rd
     greppable marker). Parity asserts the defective output; fixes are post-parity.
  2. S2: any index access whose Python counterpart can raise `IndexError` must
     replicate the throw (bounds check) or carry a marker. Silent `undefined` is a defect.
  3. S2 float formatting: non-finite -> `nan`/`inf`/`-inf` exactly (no TODO allowed);
     exponent-form divergences (`1e-05` vs `0.00001`) are accepted with a marker
     and parity-normalized.
  4. S2 int/float dispatch: use `Number.isInteger` (NOT `isSafeInteger`); integral
     floats lose ".0" (accepted, parity-normalized).
  5. S2: type-keyed dispatch dicts -> `Map` keyed by `_py_type` tags (`'str'`, `'bool'`,
     `'int'`, `'float'`, `'list'`) + constructor refs for classes; `_py_type` is a
     shared helper in tz.ts.
  6. `isTable()` positive definition: `v` is a non-null object and
     `Object.getPrototypeOf(v)` is either `Object.prototype` or `null`.
     Home module: decoder.ts, exported.
  7. None -> null extension: `null` reaching `dump_value` renders "null" where Python
     renders "None" (accepted, parity-normalized); `null` inside inline tables is
     emitted, never skipped.
  8. S2 exceptions: encoder-side `ValueError` -> `Error` and `TypeError` -> `TypeError`,
     with byte-identical messages; messages are part of the parity surface.
  9. S2 no-analog types: `Decimal` -> drop (the number path covers it); numpy/pathlib
     encoder subclasses -> preserved as no-op shims with original names.
  10. `_repr` (`%r` emulation): shared helper in tz.ts with the diff-report control-char
      vectors as its fixture set; fan-out files import it, never re-derive it.
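
A minimal sketch of how A1 and A2.6 fit together: a branded inline table is
still a plain object, so it passes `isTable()`, while a class instance does not.
`TomlTable` and `make_inline_table` are this sketch's own names;
`export` keywords are omitted.

```typescript
const INLINE_TABLE = Symbol('toml.inline_table');

// Hypothetical alias, standing in for Record<string, TomlValue>.
type TomlTable = Record<string, unknown>;

// A2.6: only plain objects and null-prototype objects count as tables.
function isTable(v: unknown): v is TomlTable {
  if (typeof v !== 'object' || v === null) return false;
  const proto: unknown = Object.getPrototypeOf(v);
  return proto === Object.prototype || proto === null;
}

// Hypothetical factory. A1: the brand is set on the plain object.
function make_inline_table(): TomlTable {
  const table: TomlTable = {};
  Object.assign(table, { [INLINE_TABLE]: true });
  return table;
}

// A1: an inline table is a table that carries the brand.
function isInlineTable(v: unknown): boolean {
  return isTable(v) && INLINE_TABLE in v;
}
```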
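
A minimal sketch of the A2.2 bounds check. `py_index` and the `IndexError` class
are hypothetical; the rulebook requires either the throw or a marker but does not name a helper.
Negative indices count from the end, as in Python.

```typescript
// Hypothetical stand-in for Python's IndexError.
class IndexError extends Error {}

// Hypothetical helper: seq[i] with Python's range semantics.
function py_index<T>(seq: ArrayLike<T>, i: number): T {
  const idx = i < 0 ? i + seq.length : i;
  if (idx < 0 || idx >= seq.length) {
    const kind = typeof seq === 'string' ? 'string' : 'list';
    throw new IndexError(`${kind} index out of range`);
  }
  return seq[idx] as T; // in range, so never a silent undefined
}

console.log(py_index([1, 2, 3], -1)); // 3
```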
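
A minimal sketch of A2.3 through A2.5 for scalars only. The tags come from A2.5.
String, list, and class entries are left out.

```typescript
// A2.5: a tag for primitives and lists, a constructor ref for classes.
function _py_type(v: unknown): unknown {
  if (typeof v === 'string') return 'str';
  if (typeof v === 'boolean') return 'bool';
  // A2.4: isInteger, so 2 ** 60 stays 'int'; NaN and Infinity fall to 'float'.
  if (typeof v === 'number') return Number.isInteger(v) ? 'int' : 'float';
  if (Array.isArray(v)) return 'list';
  if (typeof v === 'object' && v !== null) return v.constructor;
  return null;
}

// A2.3: non-finite values are spelled exactly as Python does.
function _dump_float(v: number): string {
  if (Number.isNaN(v)) return 'nan';
  if (v === Infinity) return 'inf';
  if (v === -Infinity) return '-inf';
  return String(v); // A2.3: exponent form may differ from Python (accepted-with-marker)
}

// A2.5: the type-keyed dict becomes a Map.
const dump_funcs = new Map<unknown, (v: unknown) => string>([
  ['bool', (v) => String(v)],
  ['int', (v) => String(v)],
  ['float', (v) => _dump_float(v as number)],
]);

// An integral float dispatches as 'int' and loses ".0" (A2.4).
console.log(dump_funcs.get(_py_type(2.0))?.(2.0)); // 2
```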

## DEVIATION LOG
- The bakeoff re-round on fresh files was folded into the Step 3 first-unit
  adherence review (budget scaling, dogfood only). The pilot was handled
  likewise (see selection.md).
