# Inventory audit notes (skeptic round 1)
20/20 rows CONFIRMED, 0 refuted. Corrections applied to evidence quality, not types:
- 3 decoder rows: off-by-one line citations (35 -> 36 once, 148 -> 149 twice); one recursive `load` call was mislabeled as a forward to `loads`
- encoder.py:197 row: the "misbehaves identically" claim is FALSE (Python raises `TypeError` at :188, while JS `for...in` silently does nothing) -> the translation must mark this divergence with `TODO(port)`
- encoder.py:260 row: `t` must be declared as `Array<string | number | (string | number)[]>`; otherwise the dead branch narrows to `never` under strict `tsc`
- encoder.py:203: the recursive `dump_sections` call passes raw list elements -> add a cast and a `TODO(port)` at that call site
- encoder.py:302 row: cited a nonexistent rulebook row, but the substantive claim (that the rulebook is silent) is true
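
A minimal sketch of the encoder.py:197 divergence, assuming the offending value is a non-iterable such as a number. `keysViaForIn` is a hypothetical helper, not code from the port.

```typescript
// Hypothetical helper: collects keys the way a direct for...in port would.
function keysViaForIn(value: unknown): string[] {
  const keys: string[] = [];
  // The cast only satisfies tsc; nothing is checked at runtime.
  const obj = value as Record<string, unknown>;
  // TODO(port): assuming a non-iterable such as a number, Python's
  // `for key in value` raises TypeError, but for...in runs zero iterations.
  for (const key in obj) {
    keys.push(key);
  }
  return keys;
}

keysViaForIn({ a: 1 }); // returns ["a"]
keysViaForIn(42); // returns [] with no error
```

Under that assumption, input that fails loudly in Python yields an empty result in the port, which is why the site needs the marker.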
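
A rough sketch of why the encoder.py:260 row needs the wider declaration for `t`. Only the type of `t` comes from the audit; `Scalar`, `collectItems`, and the `typeof` check are illustrative assumptions.

```typescript
// Hypothetical alias for the non-array element types.
type Scalar = string | number;

// Hypothetical function: `t` only ever holds scalars, so the array branch is dead.
function collectItems(values: Scalar[]): Scalar[] {
  // Wide declaration from the audit note.
  const t: Array<string | number | (string | number)[]> = [...values];
  const out: Scalar[] = [];
  for (const item of t) {
    // Assumed stand-in for the original list check.
    if (typeof item === "object") {
      // `item` narrows to (string | number)[] here. If `t` were declared
      // Array<string | number>, `item` would narrow to never instead.
      out.push(...item);
    } else {
      out.push(item);
    }
  }
  return out;
}

collectItems(["a", 1]); // returns ["a", 1]
```

The wider type has no runtime effect; it keeps the unreachable branch well-typed so it can be ported as-is.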
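
One possible shape for the cast at encoder.py:203, as a simplified stand-in that collects key paths rather than emitting TOML. `Table` and `collectPaths` are hypothetical names; this is not the `dump_sections` logic.

```typescript
// Hypothetical type for a TOML table.
type Table = { [key: string]: unknown };

// Hypothetical stand-in for the recursion: records each key's dotted path
// and recurses into the elements of list values.
function collectPaths(table: Table, prefix: string): string[] {
  const paths: string[] = [];
  for (const key in table) {
    const value = table[key];
    const path = prefix + key;
    paths.push(path);
    if (Array.isArray(value)) {
      for (const element of value as unknown[]) {
        // TODO(port): raw list element; the cast is unchecked, so the
        // element may not actually be a table.
        paths.push(...collectPaths(element as Table, path + "."));
      }
    }
  }
  return paths;
}

collectPaths({ a: [{ b: 1 }, 2] }, ""); // returns ["a", "a.b"]
```

The numeric element passes through the cast and contributes nothing, so the `TODO(port)` records that `tsc` is not verifying this call.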
