# Difference Report — Translation A (rulebook) vs Translation B (scratch baseline)

Source: `/tmp/dogfood/toml-src/toml/encoder.py` (toml 0.10.2). Both translations
prettier-normalized before comparison. Naming convention (B camelCase) and pure
formatting excluded. All behavioral claims below were verified by executing the
Python original and a faithful extraction of A's string logic; outputs quoted are
actual, not predicted.

Verdict key: **rulebook right** = A's rulebook-derived answer wins · **native right**
= B's independent answer wins · **both defensible** · **both wrong**.

| # | Difference | A (rulebook) | B (scratch) | Rulebook section / gap | Verdict + evidence |
|---|---|---|---|---|---|
| 1 | Embedded control chars in `_dump_str` | Reproduces source corruption via `_repr` + split/join: `_dump_str('a\x01b')` → `"ax01b"` (verified — identical to Python, which drops the escape backslash) | `escapeString` emits valid TOML: `"ab"` | S0 ("translating, not improving") answers the posture; SILENCE #5: `%r` repr had no rulebook mapping, A had to invent `_repr` | **rulebook right** (on posture). The migration's acceptance gate is behavioral comparison against the original; B's fix would make every control-char scenario diff, indistinguishable from translation errors. The fix is real and should ship — as a flagged post-parity patch (→ Amendment 1). |
| 2 | Leading control chars in `_dump_str` | Python: `_dump_str('\x01')` → **IndexError** (verified). A: silently returns `"01xundefined"` — JS out-of-bounds `parts[1]` yields `undefined`, concatenated unmarked (verified) | Returns valid `""` | Gap: rulebook has no rule for Python IndexError-raising index access vs JS silent `undefined` | **both wrong**. A fails its own standard (should throw where Python throws; instead ships unflagged garbage containing the literal text `undefined`). B intentionally diverges from the parity baseline. The gap let A's defect through tsc unflagged (→ Amendment 2). |
| 3 | Nested inline tables | Ports `"{ " + ... + " }\n"` 1:1 → reproduces Python's invalid output `t = { a = { x = 1 }\n, b = 2 }` (verified: newline inside inline table) | `dumpInlineTable` returns `{ ... }` without newline; emits valid TOML | S0 posture; rulebook/inventory silent that the source output here is malformed | **rulebook right** (same reasoning as #1: bug-for-bug first, fix post-parity → Amendment 1). B's output is what the library *should* do. |
| 4 | inf/nan floats | `_dump_float(Infinity)` → `"Infinity"` (invalid TOML, parity break vs Python's `inf`); deferred with `TODO(port)` at A:257 | `formatFloat` → `nan` / `inf` / `-inf` — byte-identical to Python `str(float)` (verified) and valid TOML | Gap: S2 int/float→number row says nothing about float *formatting* (`str(float)` vs `String(number)`) | **native right**. B achieves exact parity where A defers it; this was a knowable, closed-form mapping the rulebook should have carried (→ Amendment 3). |
| 5 | Integers beyond 2^53 | `Number.isInteger` dispatch → `2**53` emits `9007199254740992`, matching Python int output (verified) | `Number.isSafeInteger` gate → `formatFloat` forces `.0` → `9007199254740992.0`, silently converting a TOML integer to a TOML float | S2 explicit row: ints beyond MAX_SAFE_INTEGER → TODO marker, translate as number | **rulebook right**. The S2 row exists and produces the parity-correct output; B's "safety" rewrite changes the emitted type. (B's added `bigint` support is harmless scope creep.) |
| 6 | Integral floats (`5.0`) | Emits `5` (Python emits `5.0`); divergence flagged in SILENCE #4 (`Number.isInteger` dispatch loses `.0`) | Emits `5` (same divergence, unflagged) | Gap: S2 collapses int/float to `number` but never states the parity consequence | **both defensible**. The loss is inherent to the JS number model and both translations behave identically; A's marker is the only difference. The rulebook should declare the loss accepted so the parity harness can normalize it (→ Amendment 4). |
| 7 | Datetime model | tz.ts class stubs per S2 (components + raw offset; `_dump_time` drops offset per source) — can reproduce Python's `2020-01-02T03:04:05+02:00` and naive `...T03:04:05` (verified Python outputs) | JS `Date`: `toISOString()` always UTC+ms → `2020-01-02T01:04:05.000Z`; non-UTC offsets rebased, naive datetimes impossible, date-only/time-only types unrepresentable, `_dump_time` local-time rule dropped | S2 datetime row ("do NOT use JS Date") | **rulebook right**, decisively. The rule predicted exactly B's failure modes; B loses four behaviors in one design choice. |
| 8 | Dispatch table `dump_funcs` | `Map<string\|Function, DumpFunc>` keyed by `_py_type` tags + constructors; subclasses mutate the map as in Python (`TomlPreserveCommentEncoder` registers `CommentValue`) | Restructured into a `switch` in `dumpValue`. Consequences: `TomlNumpyEncoder` dropped entirely; `TomlPreserveCommentEncoder` becomes an override with duck-typed `isCommentValue` — any leaf object with a `dump` function is misclassified as a comment | S0 (same class boundaries, same control flow); SILENCE #3: type-keyed dict had no canonical mapping | **rulebook right**. The table is a load-bearing extension point: B had to delete one subclass and loosen another to absorb its removal. But S2 was silent — A invented the mapping; canonize it (→ Amendment 5). |
| 9 | Dead code: `u`-prefix strip (py:90-91) | Ported 1:1 with "unreachable, ported 1:1" comment | Removed | S0 forbids deletion | **both defensible**. Provably dead under both implementations (A's `_repr` never emits a `u` prefix); keeping it buys only line-alignment for diff debugging, deleting it changes nothing. S0's blanket ban is doing low-value work here. |
| 10 | Dead code: flatten loop in `TomlArraySeparatorEncoder.dump_list` (py:257-265) | Ported 1:1; `t: Array<string\|number\|(string\|number)[]>` per inventory :260 row so the branch survives strict tsc | Removed; plain single-pass loop | S0 + inventory encoder.py:260 row (explicitly forbids deleting the branch) | **rulebook right** — this one is *not* truly dead: a subclass overriding `dump_value` to return an array (legal in Python, where the loop consumes it) is foreclosed by B's removal. The inventory row anticipated exactly this. |
| 11 | `isTable` definition | Exclusion list: object that is not array/null/tz-class/CommentValue ⇒ table. An arbitrary class instance is **recursed into as a table** | Prototype check (`proto === Object.prototype \|\| null`) ⇒ class instances are leaf values, stringified — matching Python, where `isinstance(x, dict)` is false and instances fall to the `_dump_str(repr)` leaf path (verified) | Gap: inventory rows say "plain-object guard" but then *specify* it as an exclusion list ("not a tz.ts class instance") — which is not a plain-object test | **native right**. B's positive check is the faithful translation of `isinstance(x, dict)`; A's exclusion list misclassifies any class not on the list. Unreachable in decoder-produced data, wrong for user-supplied data (→ Amendment 6). |
| 12 | `null` in inline tables / `dump_value` fallback | `dump_inline_table(null entry)` → emits `k = "null"` (Python emits `k = "None"` — verified; text differs, entry preserved) | `dumpInlineTable` **silently drops** null/undefined entries (`continue`), despite its own doc claiming this "mirrors" Python — Python only skips None in `dump_sections`' scalar branch | S2 None→null row; silent on None *reaching* `dump_value` | **rulebook right**. A's literal port preserves the entry (only the inherent `"None"`/`"null"` repr text diverges); B drops data. Both share the `"null"` vs `"None"` text divergence — declare it accepted (→ Amendment 7). |
| 13 | `dump()` guard + error messages | `if (!f.write)` truthiness + exact source message `"You can only dump an object to a file descriptor"`; circular-ref and separator messages also byte-identical | `typeof sink?.write !== 'function'` + rewritten message `"dump() requires a sink with a write() method"` | S0/S4 (parity debugging beats TS style); SILENCE #6/#8: ValueError mapping unanswered | **rulebook right** (narrowly). Messages are part of the observable parity surface; B's stricter guard also rejects truthy non-callable `write` that Python accepts. Codify the exception mapping A improvised (→ Amendment 8). |
| 14 | API surface | All names/classes preserved: `_dict: DictFactory` param, `TomlPreserveInlineDictEncoder`, `TomlNumpyEncoder` + `TomlPathlibEncoder` as documented shims | Dropped `_dict` param, dropped numpy/pathlib encoders, renamed `TomlPreserveInlineDictEncoder` → `TomlPreserveInlineTableEncoder`, constructors take options objects | S0 (one class → one class) + S4 (names exact; renames banned beyond case convention) | **rulebook right** *for this migration's purpose* — grep-parity and scenario reuse depend on the surface. B's surface is better greenfield TS design, but that is the improvement S0 explicitly forbids. |
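
Rows 4–6 all turn on two decisions: which predicate picks the int path, and how the float path renders. A minimal sketch of both follows; the helper names (`floatText`, `dumpViaIsInteger`, `dumpViaIsSafeInteger`) are hypothetical and are not code from A or B.

```typescript
// Hypothetical float renderer, for illustration only.
function floatText(v: number): string {
  // Row 4: non-finite values use the spellings Python and TOML share.
  if (Number.isNaN(v)) return "nan";
  if (v === Infinity) return "inf";
  if (v === -Infinity) return "-inf";
  const s = String(v);
  // Append ".0" when the text has neither a decimal point nor an exponent.
  return /[.e]/.test(s) ? s : s + ".0";
}

// Dispatch in the style of A: every integral value takes the int path.
function dumpViaIsInteger(v: number): string {
  return Number.isInteger(v) ? String(v) : floatText(v);
}

// Dispatch in the style of B: unsafe integers fall through to the float path.
function dumpViaIsSafeInteger(v: number): string {
  return Number.isSafeInteger(v) ? String(v) : floatText(v);
}

console.log(dumpViaIsInteger(2 ** 53)); // 9007199254740992
console.log(dumpViaIsSafeInteger(2 ** 53)); // 9007199254740992.0
console.log(dumpViaIsInteger(5.0), dumpViaIsSafeInteger(5.0)); // 5 5
console.log(dumpViaIsInteger(-Infinity)); // -inf
```

No predicate can rescue row 6: `5.0` and `5` are the same JS value before dispatch runs.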
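
Row 7's contrast can be reproduced in isolation: a `Date` stores only an instant, while a component record keeps the offset (or its absence). `DateTimeParts` and `isoFromParts` are hypothetical stand-ins for the tz.ts stubs, and this sketch ignores sub-second precision and any special spelling of a zero offset.

```typescript
// Hypothetical component model; not the actual tz.ts interface.
interface DateTimeParts {
  year: number;
  month: number;
  day: number;
  hour: number;
  minute: number;
  second: number;
  offsetMinutes: number | null; // null marks a naive datetime
}

const pad = (n: number, width = 2): string => String(n).padStart(width, "0");

function isoFromParts(p: DateTimeParts): string {
  const base =
    `${pad(p.year, 4)}-${pad(p.month)}-${pad(p.day)}` +
    `T${pad(p.hour)}:${pad(p.minute)}:${pad(p.second)}`;
  if (p.offsetMinutes === null) return base;
  const sign = p.offsetMinutes < 0 ? "-" : "+";
  const abs = Math.abs(p.offsetMinutes);
  return `${base}${sign}${pad(Math.floor(abs / 60))}:${pad(abs % 60)}`;
}

const wall = { year: 2020, month: 1, day: 2, hour: 3, minute: 4, second: 5 };

console.log(isoFromParts({ ...wall, offsetMinutes: 120 })); // 2020-01-02T03:04:05+02:00
console.log(isoFromParts({ ...wall, offsetMinutes: null })); // 2020-01-02T03:04:05
// The Date round trip rebases to UTC and adds milliseconds.
console.log(new Date("2020-01-02T03:04:05+02:00").toISOString()); // 2020-01-02T01:04:05.000Z
```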

## Adjudications requested by the orchestrator

- **9 SILENCE markers confirmed** in A (lines 49, 59, 73, 82, 95, 182, 355, 472, 505; grep hits at 218/293 are cross-references). They encode 8 distinct unanswered questions (ValueError appears twice). All 8 verified as genuine rulebook/inventory silences.
- **B's `_dump_str` claim verified true and understated**: the original doesn't just produce malformed TOML (`'a\x01b'` → `"ax01b"`, escape backslash dropped); it **crashes** with IndexError on strings *starting* with a control character (`'\x01'`, `'\x1b[31m'`, `'\x00'`, `'\x7f'` all verified). **Ruling: reproduce exactly, don't adopt the correction** (rows 1–2): the final parity gate compares against the original, and a "corrected" port turns every control-char scenario into noise that masks real translation errors. The correction is right on the merits and belongs in a flagged post-parity patch. Note that A failed exact reproduction anyway: it matches Python on embedded control chars (row 1), but on the leading case it emits `"01xundefined"` where Python crashes (row 2, both wrong).
- **Unreachable code removal**: split ruling — the `u`-prefix strip is genuinely dead and its removal is harmless (row 9, both defensible against a too-blunt S0); the `TomlArraySeparatorEncoder` flatten loop is a live subclass extension point and its removal forecloses behavior Python permits (row 10, rulebook right).
- **Dispatch table restructure**: rulebook right (row 8) — the restructure forced B to delete `TomlNumpyEncoder` and weaken `TomlPreserveCommentEncoder` to duck typing, demonstrating the table is structural, not stylistic.
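
The `_dump_str` ruling is easier to check against a reduced model of the split/join step. This sketch assumes the input is already repr-escaped with its quotes stripped, always rejoins with `x`, and omits the source's backslash handling. `joinEscapes`, `pyIndex`, and the use of `RangeError` for IndexError are illustrative choices, not rulebook text.

```typescript
// Hypothetical bounds-checked index with Python list semantics.
// Assumption: IndexError is modeled as RangeError.
function pyIndex<T>(seq: T[], i: number): T {
  const j = i < 0 ? seq.length + i : i;
  if (j < 0 || j >= seq.length) throw new RangeError("list index out of range");
  return seq[j];
}

// Plain JS indexing: typed as string, but yields undefined out of bounds.
const unchecked = (seq: string[], i: number): string => seq[i];

// Reduced model of the split/join step; `get` decides how index 1 is read.
function joinEscapes(body: string, get: (seq: string[], i: number) => string): string {
  let parts = body.split("\\x");
  while (parts.length > 1) {
    // A leading escape leaves an empty first piece, which is discarded.
    if (parts[0] === "") parts = parts.slice(1);
    parts = [parts[0] + "x" + get(parts, 1), ...parts.slice(2)];
  }
  return `"${parts[0]}"`;
}

console.log(joinEscapes("a\\x01b", unchecked)); // "ax01b"
console.log(joinEscapes("\\x01", unchecked)); // "01xundefined"
try {
  joinEscapes("\\x01", pyIndex);
} catch (err) {
  console.log(err instanceof RangeError); // true
}
```

`strict` alone types `seq[i]` as `string`; only the separate `noUncheckedIndexedAccess` option adds `undefined` to the type of such a read.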
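
To see why the flatten loop counts as a live extension point, consider a subclass whose value dumper returns an array. The classes below are hypothetical and only approximate the shape of `TomlArraySeparatorEncoder.dump_list`; the `[ a, b,]` layout is an assumption of the sketch.

```typescript
type Dumped = string | Dumped[];

// Hypothetical base class: its own dumper never returns an array.
class FlatteningEncoder {
  separator = ",";

  dumpValue(v: number): Dumped {
    return String(v);
  }

  dumpList(values: number[]): string {
    let pending: Dumped[] = values.map((v) => this.dumpValue(v));
    let out = "[";
    while (pending.length > 0) {
      const next: Dumped[] = [];
      for (const item of pending) {
        // Arrays are unwrapped one level and deferred to the next pass.
        if (Array.isArray(item)) next.push(...item);
        else out += " " + item + this.separator;
      }
      pending = next;
    }
    return out + "]";
  }
}

// Hypothetical subclass: expands a negative value into two entries.
class MirrorEncoder extends FlatteningEncoder {
  dumpValue(v: number): Dumped {
    return v < 0 ? [String(v), String(-v)] : String(v);
  }
}

console.log(new FlatteningEncoder().dumpList([1, 2])); // [ 1, 2,]
console.log(new MirrorEncoder().dumpList([-1, 2])); // [ 2, -1, 1,]
```

The array branch never fires for the base class, yet it determines both content and ordering for the subclass.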

## Score

14 material differences: **rulebook right 9 · native right 2 · both defensible 2 · both wrong 1.**
The rulebook's wins are real (rows 5, 7, 10 are decisive, evidence-backed) but four of the nine
rest on S0 posture rather than a specific written rule, and both native-right rows plus the
both-wrong row land on questions the rulebook never answered. The rulebook's weakness is not
wrong rules — it is silence: 8 distinct SILENCEs, of which two (float formatting, index
semantics) let observable parity defects into A.

## AMENDMENT QUEUE

1. **(rows 1, 3)** Add to S0: when the source's behavior is itself defective (malformed output or crash), reproduce it bug-for-bug and mark the site `BUG(port): <repro>` — a third greppable marker alongside TODO/PERF. Parity scenarios assert the defective output; fixes ship only in a flagged post-parity patch. (B's author had to guess this policy; A reproduced bugs with no machine-findable record that they are bugs.)
2. **(row 2)** Add to S2: out-of-bounds sequence indexing raises IndexError in Python but returns `undefined` in JS. Any translated index/`.at()` access whose Python counterpart can raise must either replicate the throw (explicit bounds check) or carry a marker. Under the current rules, Translation A shipped `"01xundefined"` (silent `undefined` concatenation) with zero flags.
3. **(row 4)** Add to S2 a float-formatting row: `str(float)` ≠ `String(number)`. Mandate `nan`/`inf`/`-inf` for non-finite values (matches Python and TOML exactly — closed-form, no TODO permitted), and enumerate the residual exponent-form divergences (`1e-05` vs `0.00001`) as accepted-with-marker.
4. **(rows 5, 6)** Extend the S2 int/float row: codify `Number.isInteger` (not `isSafeInteger`) as the int/float dispatch, and declare the known loss (integral floats render without `.0`) accepted, so the parity harness normalizes it instead of each translator rediscovering the problem.
5. **(row 8)** Add to S2: Python type-keyed dispatch dicts (`{type: fn}`) map to `Map<string|Function, fn>` keyed by `_py_type` tags (`'str' | 'bool' | 'int' | 'float' | 'list'`) plus constructor references for classes; `_py_type` becomes a shared spec'd helper. Subclass contracts that mutate the table (numpy, CommentValue) depend on this.
6. **(row 11)** Replace the inventory's exclusion-list phrasing for `isTable` with a positive definition, the faithful image of `isinstance(x, dict)`: for a non-null object `v` with `proto = Object.getPrototypeOf(v)`, require `proto === Object.prototype || proto === null`. Assign it a home module (A's SILENCE #2: semantics were specified, location was not).
7. **(row 12)** Extend the None→null row: `null` reaching `dump_value`/`dump_inline_table` renders `"null"` where Python renders `"None"` — declare accepted and parity-normalized; null entries inside inline tables must be emitted, never skipped.
8. **(row 13)** Add an exceptions row to S2: encoder-side `ValueError`/`TypeError` map to `Error`/`TypeError` with byte-identical messages; messages are part of the parity surface. (A improvised this twice, at SILENCE #6/#8, and matched B only by luck.)
9. **(rows 8, 14 + SILENCEs #1, #9)** Add a no-analog-types scope row: Decimal, numpy scalars, pathlib each get an explicit disposition (drop with shim class preserved, or typed extension point). Three of A's nine SILENCEs are this one missing row.
10. **(row 1)** Canonize A's `_repr` as a shared, test-vectored helper (the `%r` emulation): quote-selection rules + escape table, with the verified control-char vectors from this report as its fixture set, so fan-out files do not re-derive CPython repr semantics independently.
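
Amendments 1 and 7 could look like this at a single call site: the trailing newline is kept and marked `BUG(port)`, and null entries are emitted. `dumpInline` and `InlineValue` are hypothetical, and leaves are limited to numbers and null to keep the sketch short.

```typescript
// Hypothetical value type for the sketch.
type InlineValue = number | null | { [key: string]: InlineValue };

function dumpInline(v: InlineValue): string {
  if (typeof v === "object" && v !== null) {
    const entries = Object.entries(v).map(([k, item]) => `${k} = ${dumpInline(item)}`);
    // BUG(port): {a: {x: 1}, b: 2} puts a newline inside the outer inline table.
    return "{ " + entries.join(", ") + " }\n";
  }
  // Null is emitted, never skipped; Python's text here is "None".
  return v === null ? '"null"' : String(v);
}

console.log(JSON.stringify(dumpInline({ a: { x: 1 }, b: 2 })));
// "{ a = { x = 1 }\n, b = 2 }\n"
```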
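
A minimal sketch of Amendments 5 and 6, assuming simplified leaf formatters. The names `_py_type`, `isTable`, `dump_funcs`, and `dump_value` come from this report, but their bodies here are illustrative; `SketchEncoder`, `SketchCommentEncoder`, `FakeComment`, and `Lookalike` are hypothetical, and `JSON.stringify` stands in for `_dump_str`.

```typescript
type DumpFunc = (v: unknown) => string;

// Tag for primitives and arrays, constructor reference for other objects.
function _py_type(v: unknown): string | Function | undefined {
  if (typeof v === "string") return "str";
  if (typeof v === "boolean") return "bool";
  if (typeof v === "number") return Number.isInteger(v) ? "int" : "float";
  if (Array.isArray(v)) return "list";
  if (typeof v === "object" && v !== null) return Object.getPrototypeOf(v)?.constructor;
  return undefined;
}

// Positive plain-object test: arrays and class instances are not tables.
function isTable(v: unknown): v is Record<string, unknown> {
  if (typeof v !== "object" || v === null) return false;
  const proto = Object.getPrototypeOf(v);
  return proto === Object.prototype || proto === null;
}

// Assumption: JSON.stringify replaces _dump_str for this sketch.
const dumpText: DumpFunc = (v) => JSON.stringify(String(v));

class SketchEncoder {
  dump_funcs = new Map<string | Function, DumpFunc>();

  constructor() {
    this.dump_funcs.set("str", dumpText);
    this.dump_funcs.set("bool", (v) => String(v));
    this.dump_funcs.set("int", (v) => String(v));
    this.dump_funcs.set("float", (v) => String(v));
    this.dump_funcs.set("list", (v) =>
      "[" + (v as unknown[]).map((u) => this.dump_value(u)).join(", ") + "]",
    );
  }

  dump_value(v: unknown): string {
    const key = _py_type(v);
    const fn = key === undefined ? undefined : this.dump_funcs.get(key);
    // Unregistered types fall back to the string path.
    return (fn ?? dumpText)(v);
  }
}

// Hypothetical stand-in for CommentValue.
class FakeComment {
  dump(): string {
    return "1 # note";
  }
}

// Hypothetical unrelated class that also happens to expose dump().
class Lookalike {
  dump(): string {
    return "wrong path";
  }
  toString(): string {
    return "lookalike";
  }
}

class SketchCommentEncoder extends SketchEncoder {
  constructor() {
    super();
    this.dump_funcs.set(FakeComment, (v) => (v as FakeComment).dump());
  }
}

const enc = new SketchCommentEncoder();
console.log(enc.dump_value(new FakeComment())); // 1 # note
console.log(enc.dump_value(new Lookalike())); // "lookalike"
console.log(isTable({}), isTable(new Lookalike())); // true false
```

Keying on the constructor avoids the duck-typing misclassification in row 8. One caveat for the amendment text: `isinstance(x, dict)` also accepts dict subclasses, so any port that models those as classes needs an explicit allowance in `isTable`.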
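
For Amendment 10, the ASCII part of CPython's string repr is small enough to sketch with this report's control-char inputs as fixtures. `asciiRepr` is a hypothetical name, not A's `_repr`; it rejects non-ASCII input because that range depends on Unicode printability tables.

```typescript
// Hypothetical %r emulation, ASCII range only.
function asciiRepr(s: string): string {
  // Single quotes, unless the text contains ' and no ".
  const quote = s.includes("'") && !s.includes('"') ? '"' : "'";
  let out: string = quote;
  for (const ch of s) {
    const code = ch.charCodeAt(0);
    if (code > 0x7f) throw new RangeError("non-ASCII input is outside this sketch");
    if (ch === quote || ch === "\\") out += "\\" + ch;
    else if (ch === "\t") out += "\\t";
    else if (ch === "\n") out += "\\n";
    else if (ch === "\r") out += "\\r";
    // Remaining control characters and DEL use two lowercase hex digits.
    else if (code < 0x20 || code === 0x7f) out += "\\x" + code.toString(16).padStart(2, "0");
    else out += ch;
  }
  return out + quote;
}

// [input, expected repr text]
const reprVectors: Array<[string, string]> = [
  ["a\x01b", "'a\\x01b'"],
  ["\x01", "'\\x01'"],
  ["\x1b[31m", "'\\x1b[31m'"],
  ["\x00", "'\\x00'"],
  ["\x7f", "'\\x7f'"],
];

console.log(reprVectors.every(([input, want]) => asciiRepr(input) === want)); // true
```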
