# Stress-test file selection (criteria, not taste)
Selected: encoder.py (304 lines). Score rationale:
- exercises amendment A1 (InlineTableDict sentinel, encoder.py:227), the newest and least-tested rule
- exercises 10 of the 20 inventory rows, including both UNKNOWN-class decisions
- contains 2 dead branches (py2 guard at line 87, unreachable list branch at line 260),
  which test the port-dead-code-1:1 posture
- contains the dispatch table dump_funcs (lines 135-141), which tests the dict->object
  and function-map mappings
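
A minimal sketch of why the sentinel and the dispatch table stress the mapping rules: the table is keyed by Python type, and it tests the dict->object + function-map mapping. Only the names `InlineTableDict` and `dump_funcs` come from these notes; the class bodies, dumper functions, output format, and the helpers `make_inline_table`, `dump_list`, `dump_value`, and `dump_funcs_by_tag` are simplified stand-ins, not the code in encoder.py.

```python
import json


class InlineTableDict:
    """Sentinel: a marker class."""


def make_inline_table(**items):
    # Hypothetical helper: the sentinel is applied by dynamic multiple inheritance.
    class InlineTable(dict, InlineTableDict):
        pass

    return InlineTable(**items)


def dump_list(items):
    # Simplified helper: recurse through the dispatcher for each element.
    return "[" + ", ".join(dump_value(item) for item in items) + "]"


# Source-side shape: a dict from type to function.
dump_funcs = {
    str: json.dumps,  # simplification: JSON quoting stands in for TOML quoting
    bool: lambda v: str(v).lower(),
    int: str,
    float: str,
    list: dump_list,
}

# Tag-keyed form: type keys become string tags ('str', 'bool', 'int', 'float', 'list').
dump_funcs_by_tag = {t.__name__: fn for t, fn in dump_funcs.items()}


def dump_value(v):
    # The sentinel has the same contents as a plain dict; only its class differs.
    if isinstance(v, InlineTableDict):
        pairs = ", ".join(f"{k} = {dump_value(x)}" for k, x in v.items())
        return "{ " + pairs + " }"
    # Exact-type lookup keeps bool separate from int, though bool subclasses int.
    fn = dump_funcs_by_tag.get(type(v).__name__)
    if fn is None:
        # Other class instances fall to the string leaf path.
        return dump_funcs_by_tag["str"](repr(v))
    return fn(v)


print(dump_value([1, True, "a"]))          # [1, true, "a"]
print(dump_value(make_inline_table(x=1)))  # { x = 1 }
```

A port has two things to preserve: a runtime tag for each key type, and some marker that distinguishes the sentinel from a plain dict (amendment A1 uses a Symbol brand set on the plain object).
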

Rejected:
- decoder.py (1057 lines): too large for a diff the inspector can hold
- tz.py, ordered.py, `__init__.py`: too trivial to indict any rule

Pilot run: FOLDED into Step 3's first unit for this scaled-down dogfood, so the
reviewers of that unit carry the adherence question. Logged as a deviation.
